---
name: theme-factory
description: Toolkit for styling artifacts with a theme. Artifacts can be slides, docs, reports, HTML landing pages, etc. Apply any of 10 preset color/font themes to an artifact that has been created, or generate a new theme on the fly.
license: Complete terms in LICENSE.txt
---


# Theme Factory Skill

This skill provides a curated collection of professional themes, each with a carefully selected color palette and font pairing. Once a theme is chosen, it can be applied to any artifact.

## Purpose

Use this skill to apply consistent, professional styling to slide decks and other artifacts. Each theme includes:
- A cohesive color palette with hex codes
- Complementary font pairings for headers and body text
- A distinct visual identity suitable for different contexts and audiences

## Usage Instructions

To apply styling to a slide deck or other artifact:

1. **Show the theme showcase**: Display `theme-showcase.pdf` so the user can see all available themes. Show the file as-is; do not modify it.
2. **Ask for their choice**: Ask which theme to apply to the artifact.
3. **Wait for selection**: Get explicit confirmation of the chosen theme.
4. **Apply the theme**: Apply the selected theme's colors and fonts to the artifact.
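
Steps 2 and 3 hinge on getting one unambiguous choice. Below is a minimal sketch of how a reply could be matched against the names listed under Themes Available. The `resolve_choice` helper is hypothetical, and accepting a list number as well as a name is an assumption.

```python
from typing import Optional

# Theme names in the order listed under "Themes Available".
THEMES = [
    "Ocean Depths", "Sunset Boulevard", "Forest Canopy", "Modern Minimalist",
    "Golden Hour", "Arctic Frost", "Desert Rose", "Tech Innovation",
    "Botanical Garden", "Midnight Galaxy",
]


def resolve_choice(reply: str) -> Optional[str]:
    """Hypothetical helper: return the one theme a reply names, else None."""
    text = reply.strip().lower()

    # Assumption: a bare number refers to the 1-based position in the list.
    if text.isdecimal():
        index = int(text)
        return THEMES[index - 1] if 1 <= index <= len(THEMES) else None

    # Accept the reply only if it mentions exactly one theme name.
    matches = [name for name in THEMES if name.lower() in text]
    return matches[0] if len(matches) == 1 else None


print(resolve_choice("Let's use golden hour"))       # Golden Hour
print(resolve_choice("Desert Rose or Golden Hour"))  # None
```

A `None` result means asking again rather than guessing. Substring matching ignores negation ("not Golden Hour"), so a match should still be confirmed with the user.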

## Themes Available

The following 10 themes are available, each showcased in `theme-showcase.pdf`:

1. **Ocean Depths** - Professional and calming maritime theme
2. **Sunset Boulevard** - Warm and vibrant sunset colors
3. **Forest Canopy** - Natural and grounded earth tones
4. **Modern Minimalist** - Clean and contemporary grayscale
5. **Golden Hour** - Rich and warm autumnal palette
6. **Arctic Frost** - Cool and crisp winter-inspired theme
7. **Desert Rose** - Soft and sophisticated dusty tones
8. **Tech Innovation** - Bold and modern tech aesthetic
9. **Botanical Garden** - Fresh and organic garden colors
10. **Midnight Galaxy** - Dramatic and cosmic deep tones

## Theme Details

Each theme is defined by a file in the `themes/` directory. Its specification includes:
- A cohesive color palette with hex codes
- Complementary font pairings for headers and body text
- A distinct visual identity suitable for different contexts and audiences
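
As a rough sketch, the palette and fonts could be read into a small structure like this one. The file layout follows theme files such as `themes/golden-hour.md`: a title line, a short description, a `## Color Palette` section whose entries give a color name, a hex code in backticks and its role, and a `## Typography` section with `Headers` and `Body Text` entries. The sample values and the `Theme` and `parse_theme` names are placeholders.

```python
import re
from dataclasses import dataclass
from typing import Dict

# Theme file layout with placeholder values, not a real theme file.
SAMPLE = """\
# Example Theme

A plain placeholder theme.

## Color Palette

- **White**: `#FFFFFF` - Backgrounds
- **Charcoal**: `#1A1A1A` - Text

## Typography

- **Headers**: Georgia
- **Body Text**: Arial
"""


@dataclass
class Theme:
    """Hypothetical in-memory form of a theme specification."""
    name: str
    colors: Dict[str, str]  # color label -> six-digit hex code
    header_font: str
    body_font: str


def parse_theme(text: str) -> Theme:
    """Hypothetical parser for the layout above."""
    title = re.search(r"^# (.+)$", text, re.MULTILINE)
    if title is None:
        raise ValueError("theme file has no title line")

    # Collect every "- **Label**: value" line into a dictionary.
    fields = dict(re.findall(r"^- \*\*(.+?)\*\*: (.+)$", text, re.MULTILINE))

    # Treat any entry whose value starts with `#RRGGBB` in backticks as a palette entry.
    colors = dict(re.findall(r"^- \*\*(.+?)\*\*: `(#[0-9A-Fa-f]{6})`",
                             text, re.MULTILINE))

    # "Headers" and "Body Text" are the labels for the font pairing.
    return Theme(title.group(1), colors, fields["Headers"], fields["Body Text"])


theme = parse_theme(SAMPLE)
print(theme.colors)  # {'White': '#FFFFFF', 'Charcoal': '#1A1A1A'}
```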

## Application Process

After a theme is selected:
1. Read the corresponding theme file from the `themes/` directory
2. Apply the specified colors and fonts consistently throughout the artifact
3. Ensure text has enough contrast against its background to stay readable
4. Maintain the theme's visual identity across all slides or pages
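
For an HTML artifact, steps 2 and 3 can be sketched as follows. This skill does not prescribe a contrast metric, so the WCAG 2 contrast ratio with the 4.5:1 level AA minimum for normal text is swapped in as one reasonable choice. The function names, CSS variable names, and sample values are hypothetical.

```python
def relative_luminance(hex_color: str) -> float:
    """WCAG 2 relative luminance of a #RRGGBB color."""
    channels = [int(hex_color[i:i + 2], 16) / 255 for i in (1, 3, 5)]
    # Convert each sRGB channel to linear light before weighting.
    r, g, b = (c / 12.92 if c <= 0.04045 else ((c + 0.055) / 1.055) ** 2.4
               for c in channels)
    return 0.2126 * r + 0.7152 * g + 0.0722 * b


def contrast_ratio(a: str, b: str) -> float:
    """Ratio from 1 (identical luminance) to 21 (black on white)."""
    darker, lighter = sorted((relative_luminance(a), relative_luminance(b)))
    return (lighter + 0.05) / (darker + 0.05)


def theme_css(background: str, text: str, header_font: str, body_font: str) -> str:
    """Hypothetical helper: build CSS, rejecting low-contrast color pairs."""
    # Assumption: WCAG level AA for normal text is the readability bar.
    if contrast_ratio(background, text) < 4.5:
        raise ValueError("text/background contrast is below 4.5:1")

    # Hypothetical variable names; each color is defined once and reused.
    return "\n".join([
        f":root {{ --bg: {background}; --text: {text}; }}",
        f"body {{ background: var(--bg); color: var(--text); font-family: '{body_font}'; }}",
        f"h1, h2, h3 {{ font-family: '{header_font}'; }}",
    ])


print(round(contrast_ratio("#000000", "#FFFFFF"), 1))  # 21.0
css = theme_css("#FFFFFF", "#1A1A1A", "Georgia", "Arial")
```

Defining colors once as variables helps with step 4, since every page draws from the same values.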

## Create Your Own Theme

When none of the existing themes fit an artifact, create a custom theme. Use any description or other inputs the user provides to choose appropriate colors and fonts, following the pattern of the themes above. Give the theme a name in the same style that describes what its color and font combination represents. Show the generated theme to the user for review, then apply it as described above once it is confirmed.
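
One way to present a custom theme for review is to render it as a short text specification. This is a minimal sketch that follows the layout of theme files such as `themes/golden-hour.md`: the `render_theme` helper and the theme name, colors, and fonts are hypothetical placeholders.

```python
import re
from typing import Dict, Tuple


def render_theme(name: str, description: str,
                 colors: Dict[str, Tuple[str, str]],
                 header_font: str, body_font: str) -> str:
    """Hypothetical helper: format a custom theme as markdown for review."""
    # Reject malformed colors before the theme is shown to the user.
    for label, (value, role) in colors.items():
        if not re.fullmatch(r"#[0-9A-Fa-f]{6}", value):
            raise ValueError(f"{label}: {value!r} is not a #RRGGBB hex code")

    # Layout: title, description, palette entries, then the font pairing.
    lines = [f"# {name}", "", description, "", "## Color Palette", ""]
    lines += [f"- **{label}**: `{value}` - {role}"
              for label, (value, role) in colors.items()]
    lines += ["", "## Typography", ""]
    lines += [f"- **Headers**: {header_font}", f"- **Body Text**: {body_font}"]
    return "\n".join(lines)


# Placeholder values for a brief such as "warm coffee-shop feel".
preview = render_theme(
    "Morning Roast",
    "A warm coffee-shop palette.",
    {
        "Cream": ("#F5EDE3", "Backgrounds"),
        "Espresso": ("#3B2A20", "Text"),
        "Caramel": ("#B5651D", "Accent"),
    },
    header_font="Georgia",
    body_font="Arial",
)
print(preview)
```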
