# Arctic Frost

A cool, crisp, winter-inspired theme that conveys clarity, precision, and professionalism.

## Color Palette

- **Ice Blue**: `#d4e4f7` - Light backgrounds and highlights
- **Steel Blue**: `#4a6fa5` - Primary accent color
- **Silver**: `#c0c0c0` - Metallic accent elements
- **Crisp White**: `#fafafa` - Clean backgrounds and text
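
Three of the four colors are light, so it can help to check which pairings stay readable as text on a background. This is a minimal sketch using the WCAG 2 contrast-ratio formula. The hex values come from the palette; the helper names and the tested pairings are hypothetical, and the WCAG AA threshold is an assumption rather than a requirement of the theme.

```python
# Hex values are from the Arctic Frost palette; the key names are illustrative.
PALETTE = {
    "ice_blue": "#d4e4f7",
    "steel_blue": "#4a6fa5",
    "silver": "#c0c0c0",
    "crisp_white": "#fafafa",
}

# Assumption: WCAG 2 AA minimum for normal-size text, not set by the theme.
AA_NORMAL_TEXT = 4.5


def relative_luminance(hex_color: str) -> float:
    """Hypothetical helper: WCAG 2 relative luminance of a #rrggbb color."""
    digits = hex_color.lstrip("#")
    channels = [int(digits[i:i + 2], 16) / 255 for i in (0, 2, 4)]
    # Undo the sRGB gamma encoding to get linear-light channel values.
    r, g, b = (
        c / 12.92 if c <= 0.04045 else ((c + 0.055) / 1.055) ** 2.4
        for c in channels
    )
    return 0.2126 * r + 0.7152 * g + 0.0722 * b


def contrast_ratio(first: str, second: str) -> float:
    """Hypothetical helper: ratio from 1 (identical) to 21 (black on white)."""
    lighter, darker = sorted(
        (relative_luminance(first), relative_luminance(second)), reverse=True
    )
    return (lighter + 0.05) / (darker + 0.05)


# Example (text, background) pairings, chosen for illustration only.
for text, background in [
    ("crisp_white", "steel_blue"),
    ("steel_blue", "ice_blue"),
    ("crisp_white", "silver"),
]:
    ratio = contrast_ratio(PALETTE[text], PALETTE[background])
    verdict = "meets" if ratio >= AA_NORMAL_TEXT else "misses"
    print(f"{text} on {background}: {ratio:.2f}:1 ({verdict} AA)")
```

By this measure, Crisp White and Steel Blue meet the 4.5:1 threshold in either order. Steel Blue on Ice Blue clears only the 3:1 level that WCAG allows for large text, so it likely suits headers better than body copy.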

## Typography

- **Headers**: DejaVu Sans Bold
- **Body Text**: DejaVu Sans
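
Both roles use the same family and differ only in weight. One way to apply them is sketched here, assuming an HTML target. The selectors, the `sans-serif` fallback, and the `font_rule` helper are hypothetical; 700 and 400 are the standard CSS weights for bold and normal.

```python
# Family and weights follow the theme; the selectors are assumptions.
TYPOGRAPHY = {
    "h1, h2, h3": ("DejaVu Sans", 700),  # Headers: DejaVu Sans Bold
    "body": ("DejaVu Sans", 400),        # Body text: DejaVu Sans
}


def font_rule(selector: str, family: str, weight: int) -> str:
    """Hypothetical helper: build one CSS rule with a generic fallback font."""
    return (
        f'{selector} {{ font-family: "{family}", sans-serif; '
        f"font-weight: {weight}; }}"
    )


# Emit one rule per line, in the order the roles are declared.
css = "\n".join(
    font_rule(selector, family, weight)
    for selector, (family, weight) in TYPOGRAPHY.items()
)
print(css)
```

Selecting bold through `font-weight` keeps a single family name, and the fallback takes over when DejaVu Sans is not installed.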

## Best Used For

Healthcare presentations, technology solutions, winter sports, clean tech, and pharmaceutical content.
