# Botanical Garden

A fresh, organic theme with vibrant, garden-inspired colors for lively presentations.

## Color Palette

- **Fern Green**: `#4a7c59` - Rich natural green
- **Marigold**: `#f9a620` - Bright floral accent
- **Terracotta**: `#b7472a` - Earthy warm tone
- **Cream**: `#f5f3ed` - Soft neutral background

## Typography

- **Headers**: DejaVu Serif Bold
- **Body Text**: DejaVu Sans
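
The palette and fonts above could be applied to an HTML presentation as CSS. Here is a minimal sketch, assuming CSS is the target format. The hex values and font names come from this theme; the `to_css` helper, the variable names, the selectors, the fallback fonts, and the use of Fern Green for headers are illustrative assumptions.

```python
# Hex values come from the theme; the slug names are assumptions.
PALETTE = {
    "fern-green": "#4a7c59",
    "marigold": "#f9a620",
    "terracotta": "#b7472a",
    "cream": "#f5f3ed",
}


def to_css(palette: dict) -> str:
    """Hypothetical helper: render the theme as a CSS stylesheet string."""
    # Emit one CSS custom property per palette color.
    variables = "\n".join(f"  --{name}: {value};" for name, value in palette.items())
    return (
        f":root {{\n{variables}\n}}\n"
        # Headers: bold weight of DejaVu Serif. The selectors, the green
        # text color, and the serif fallback are assumptions.
        'h1, h2, h3 { font-family: "DejaVu Serif", serif; '
        "font-weight: bold; color: var(--fern-green); }\n"
        # Body: DejaVu Sans on Cream. The sans-serif fallback is an assumption.
        'body { font-family: "DejaVu Sans", sans-serif; '
        "background: var(--cream); }\n"
    )


if __name__ == "__main__":
    print(to_css(PALETTE))
```

Defining each color once as a custom property lets accent elements reference `var(--marigold)` or `var(--terracotta)` without repeating hex values.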

## Best Used For

Garden centers, food presentations, farm-to-table content, botanical brands, natural products.
