# Desert Rose

A soft, sophisticated theme with dusty, muted tones, well suited to elegant presentations.

## Color Palette

- **Dusty Rose**: `#d4a5a5` - Soft primary color
- **Clay**: `#b87d6d` - Earthy accent
- **Sand**: `#e8d5c4` - Warm neutral background
- **Deep Burgundy**: `#5d2e46` - Rich dark contrast
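
Muted tones can be hard to read against one another, so it may help to check which palette colors work as text on Sand. This is a minimal sketch using the WCAG 2 contrast-ratio formula. The hex values come from the palette above; the names `PALETTE`, `relative_luminance`, and `contrast_ratio` are hypothetical, and using WCAG's 4.5:1 threshold for normal-size text is an assumption rather than a theme requirement.

```python
# Hypothetical name; hex values are the Desert Rose palette.
PALETTE = {
    "dusty_rose": "#d4a5a5",
    "clay": "#b87d6d",
    "sand": "#e8d5c4",
    "deep_burgundy": "#5d2e46",
}


def relative_luminance(hex_color: str) -> float:
    """Hypothetical helper: WCAG relative luminance of a '#rrggbb' color."""
    digits = hex_color.lstrip("#")
    # Split into R, G, B and scale each channel to the 0..1 range.
    channels = [int(digits[i:i + 2], 16) / 255 for i in (0, 2, 4)]
    # Convert gamma-encoded sRGB values to linear light.
    r, g, b = (
        c / 12.92 if c <= 0.04045 else ((c + 0.055) / 1.055) ** 2.4
        for c in channels
    )
    return 0.2126 * r + 0.7152 * g + 0.0722 * b


def contrast_ratio(first: str, second: str) -> float:
    """Hypothetical helper: contrast ratio from 1 (identical) to 21 (black on white)."""
    darker, lighter = sorted((relative_luminance(first), relative_luminance(second)))
    return (lighter + 0.05) / (darker + 0.05)


# Assumption: 4.5:1 (WCAG AA, normal-size text) is the readability bar.
readable_on_sand = [
    name
    for name, color in PALETTE.items()
    if contrast_ratio(color, PALETTE["sand"]) >= 4.5
]
print(readable_on_sand)  # ['deep_burgundy']
```

Under that threshold, Deep Burgundy is the only palette color that passes on Sand, so Dusty Rose and Clay are likely better kept for fills and accents.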

## Typography

- **Headers**: FreeSans Bold
- **Body Text**: FreeSans
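
For HTML output, these font choices could be turned into CSS rules. This is a minimal sketch, assuming FreeSans Bold is reached as the bold weight of the FreeSans family. The `font_rule` helper, the `h1, h2, h3` and `body` selectors, and the `sans-serif` fallback are assumptions added for illustration.

```python
def font_rule(selector: str, family: str, weight: str) -> str:
    """Hypothetical helper: build one CSS rule that sets font family and weight."""
    # Assumption: fall back to a generic sans-serif when the family is not installed.
    return f'{selector} {{ font-family: "{family}", sans-serif; font-weight: {weight}; }}'


# Assumption: headers map to h1-h3 and body text maps to the body element.
css = "\n".join([
    font_rule("h1, h2, h3", "FreeSans", "bold"),  # Headers: FreeSans Bold
    font_rule("body", "FreeSans", "normal"),      # Body Text: FreeSans
])
print(css)
```

Because both roles share one family, weight rather than typeface is what sets headers apart from body text.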

## Best Used For

Fashion presentations, beauty brands, wedding planning, interior design, and boutique businesses.
