# Forest Canopy

A natural and grounded theme featuring earth tones inspired by dense forest environments.

## Color Palette

- **Forest Green**: `#2d4a2b` - Primary dark green
- **Sage**: `#7d8471` - Muted green accent
- **Olive**: `#a4ac86` - Light accent color
- **Ivory**: `#faf9f6` - Light backgrounds, and text on dark backgrounds
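
Not every pairing in this palette is equally legible. The minimal sketch below checks text/background pairs using the WCAG 2 contrast ratio. The hex values come from the list above; using WCAG as the yardstick, the 4.5:1 AA threshold for normal-size text, and the names `PALETTE`, `luminance`, and `contrast` are assumptions made for illustration, not part of the theme.

```python
from itertools import combinations

# Hex values from the Forest Canopy palette; the dict name is hypothetical.
PALETTE = {
    "Forest Green": "#2d4a2b",
    "Sage": "#7d8471",
    "Olive": "#a4ac86",
    "Ivory": "#faf9f6",
}

# Assumption: WCAG 2 AA minimum for normal-size text is the target.
AA_NORMAL_TEXT = 4.5


def luminance(hex_color: str) -> float:
    """Relative luminance of a #rrggbb sRGB color (hypothetical helper)."""
    channels = [int(hex_color[i:i + 2], 16) / 255 for i in (1, 3, 5)]
    # Undo the sRGB transfer curve to get linear-light values.
    r, g, b = (
        c / 12.92 if c <= 0.04045 else ((c + 0.055) / 1.055) ** 2.4
        for c in channels
    )
    return 0.2126 * r + 0.7152 * g + 0.0722 * b


def contrast(color_a: str, color_b: str) -> float:
    """WCAG contrast ratio from 1 to 21; argument order does not matter."""
    lighter, darker = sorted((luminance(color_a), luminance(color_b)), reverse=True)
    return (lighter + 0.05) / (darker + 0.05)


# Report every unordered pair of palette colors.
for name_a, name_b in combinations(PALETTE, 2):
    ratio = contrast(PALETTE[name_a], PALETTE[name_b])
    verdict = "meets AA" if ratio >= AA_NORMAL_TEXT else "below AA"
    print(f"{name_a} / {name_b}: {ratio:.2f} ({verdict})")
```

By this measure, only Forest Green with Ivory clears 4.5:1, which suggests using that pair for body text and keeping Sage and Olive as accents.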

## Typography

- **Headers**: FreeSerif Bold
- **Body Text**: FreeSans
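
For HTML output, these font choices could be expressed as CSS rules. This is a minimal sketch, assuming "FreeSerif Bold" means the FreeSerif family at bold weight. The `h1` to `h3` and `body` selectors, the generic `serif` and `sans-serif` fallbacks, and the `typography_css` helper are hypothetical additions.

```python
def typography_css(header_font: str = "FreeSerif", body_font: str = "FreeSans") -> str:
    """Return CSS rules for headers and body text (hypothetical helper)."""
    # Assumption: the selectors and generic fallback families are illustrative;
    # the theme itself names only FreeSerif Bold and FreeSans.
    header_rule = (
        f'h1, h2, h3 {{ font-family: "{header_font}", serif; font-weight: bold; }}'
    )
    body_rule = f'body {{ font-family: "{body_font}", sans-serif; }}'
    return f"{header_rule}\n{body_rule}\n"


print(typography_css())
```

The generic fallbacks keep the serif/sans-serif contrast between headers and body text on systems where the named fonts are not installed.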

## Best Used For

Environmental presentations, sustainability reports, outdoor brands, wellness content, organic products.
