# Golden Hour

A rich, warm autumnal palette that creates an inviting, sophisticated atmosphere.

## Color Palette

- **Mustard Yellow**: `#f4a900` - Bold primary accent
- **Terracotta**: `#c1666b` - Warm secondary color
- **Warm Beige**: `#d4b896` - Neutral backgrounds
- **Chocolate Brown**: `#4a403a` - Dark text and anchors
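
One way to check the text and background roles above is to compute the WCAG 2 contrast ratio for each color against Warm Beige. This is a minimal sketch: the hex values come from the palette, while the dictionary keys, the function names, and the use of the WCAG AA threshold of 4.5:1 for normal-size text are assumptions, not part of the theme.

```python
# Hex values come from the palette; the key names are hypothetical.
PALETTE = {
    "mustard_yellow": "#f4a900",
    "terracotta": "#c1666b",
    "warm_beige": "#d4b896",
    "chocolate_brown": "#4a403a",
}

# Assumption: WCAG AA minimum for normal-size text is the target.
AA_NORMAL_TEXT = 4.5


def relative_luminance(hex_color: str) -> float:
    """Return the WCAG 2 relative luminance of a #rrggbb color."""
    digits = hex_color.lstrip("#")
    # Scale each 8-bit channel to the range 0..1.
    channels = [int(digits[i:i + 2], 16) / 255 for i in (0, 2, 4)]
    # Undo sRGB gamma encoding to get linear-light values.
    r, g, b = (
        c / 12.92 if c <= 0.04045 else ((c + 0.055) / 1.055) ** 2.4
        for c in channels
    )
    return 0.2126 * r + 0.7152 * g + 0.0722 * b


def contrast_ratio(first: str, second: str) -> float:
    """Return the contrast ratio (1 to 21); argument order does not matter."""
    darker, lighter = sorted(
        (relative_luminance(first), relative_luminance(second))
    )
    return (lighter + 0.05) / (darker + 0.05)


if __name__ == "__main__":
    background = PALETTE["warm_beige"]
    for name in ("chocolate_brown", "terracotta", "mustard_yellow"):
        ratio = contrast_ratio(PALETTE[name], background)
        verdict = "pass" if ratio >= AA_NORMAL_TEXT else "fail"
        print(f"{name} on warm_beige: {ratio:.2f}:1 ({verdict})")
```

Under this threshold, Chocolate Brown on Warm Beige passes, while Terracotta and Mustard Yellow do not, which suggests keeping those two as accents rather than body text on a beige background.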

## Typography

- **Headers**: FreeSans Bold
- **Body Text**: FreeSans
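
For HTML output, these font choices could be turned into CSS as in the sketch below. It assumes FreeSans is installed on the target system and that FreeSans Bold is selected as the bold weight of the same family; the selectors, the `sans-serif` fallback, and the helper names are hypothetical.

```python
# Assumption: a generic fallback for systems without FreeSans.
FONT_STACK = '"FreeSans", sans-serif'

# Hypothetical mapping of theme roles to CSS selectors and weights.
ROLES = {
    "h1, h2, h3": 700,  # Headers: FreeSans Bold
    "body": 400,        # Body Text: FreeSans (regular weight)
}


def typography_css() -> str:
    """Build one CSS rule per role, separated by newlines."""
    return "\n".join(
        f"{selector} {{ font-family: {FONT_STACK}; font-weight: {weight}; }}"
        for selector, weight in ROLES.items()
    )


if __name__ == "__main__":
    print(typography_css())
```

Because headers and body text share one family, the hierarchy here comes from weight rather than from a second typeface.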

## Best Used For

Restaurant presentations, hospitality brands, fall campaigns, cozy lifestyle content, and artisan products.
