# Midnight Galaxy

A dramatic, cosmic theme of deep purples and mystical tones for high-impact presentations.

## Color Palette

- **Deep Purple**: `#2b1e3e` - Rich dark base
- **Cosmic Blue**: `#4a4e8f` - Mystical mid-tone
- **Lavender**: `#a490c2` - Soft accent color
- **Silver**: `#e6e6fa` - Light highlights and text
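
Because the base color is dark, it can help to check which of the other three colors stay readable as text on it. The sketch below uses the WCAG 2 contrast-ratio formula and its 4.5:1 AA threshold for normal-size text. Both are assumptions brought in for illustration rather than part of this theme, and the names `PALETTE`, `relative_luminance`, and `contrast_ratio` are hypothetical.

```python
# Hypothetical names throughout; only the hex values come from the theme.
PALETTE = {
    "deep_purple": "#2b1e3e",
    "cosmic_blue": "#4a4e8f",
    "lavender": "#a490c2",
    "silver": "#e6e6fa",
}

# Assumption: WCAG 2 AA minimum contrast for normal-size text.
AA_NORMAL_TEXT = 4.5


def relative_luminance(hex_color: str) -> float:
    """Return the WCAG relative luminance of a '#rrggbb' sRGB color."""
    digits = hex_color.lstrip("#")
    # Scale each 8-bit channel to the range 0..1.
    channels = [int(digits[i:i + 2], 16) / 255 for i in (0, 2, 4)]
    # Convert gamma-encoded sRGB values to linear light.
    r, g, b = [
        c / 12.92 if c <= 0.04045 else ((c + 0.055) / 1.055) ** 2.4
        for c in channels
    ]
    return 0.2126 * r + 0.7152 * g + 0.0722 * b


def contrast_ratio(first: str, second: str) -> float:
    """Return the contrast ratio between two colors, from 1 to 21."""
    lighter, darker = sorted(
        (relative_luminance(first), relative_luminance(second)), reverse=True
    )
    return (lighter + 0.05) / (darker + 0.05)


# Compare each remaining color against the dark base.
for name in ("cosmic_blue", "lavender", "silver"):
    ratio = contrast_ratio(PALETTE[name], PALETTE["deep_purple"])
    verdict = "pass" if ratio >= AA_NORMAL_TEXT else "fail"
    print(f"{name} on deep_purple: {ratio:.2f}:1 ({verdict})")
```

Under this check, Silver and Lavender clear the threshold on Deep Purple while Cosmic Blue does not, so Cosmic Blue is likely better suited to fills and shapes than to text on the base color.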

## Typography

- **Headers**: FreeSans Bold
- **Body Text**: FreeSans
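
For HTML-based slides, one way to apply these two font roles is to generate a CSS rule for each. This is a minimal sketch, assuming FreeSans is available to the browser and that "FreeSans Bold" maps to the FreeSans family at weight 700. The selectors, the `sans-serif` fallback, and the names `TYPOGRAPHY` and `typography_css` are hypothetical choices, not part of the theme.

```python
# Hypothetical mapping of CSS selector to (font family, font weight).
# Assumption: "FreeSans Bold" is the FreeSans family at weight 700.
TYPOGRAPHY = {
    "h1, h2, h3": ("FreeSans", 700),  # Headers
    "body": ("FreeSans", 400),        # Body text
}


def typography_css(rules: dict, fallback: str = "sans-serif") -> str:
    """Return one single-line CSS rule per selector."""
    lines = []
    for selector, (family, weight) in rules.items():
        # The generic fallback (an assumption) applies if FreeSans is missing.
        lines.append(
            f'{selector} {{ font-family: "{family}", {fallback}; '
            f"font-weight: {weight}; }}"
        )
    return "\n".join(lines)


print(typography_css(TYPOGRAPHY))
```

Both roles share one family, so headers and body text are distinguished by weight rather than by typeface.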

## Best Used For

Presentations for the entertainment industry, gaming, nightlife venues, luxury brands, and creative agencies.
