# Modern Minimalist

A clean, contemporary theme built on cool grays and white, a neutral palette that suits a wide range of content.

## Color Palette

- **Charcoal**: `#36454f` - Primary dark color
- **Slate Gray**: `#708090` - Medium gray for accents
- **Light Gray**: `#d3d3d3` - Backgrounds and dividers
- **White**: `#ffffff` - Text and clean backgrounds
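
Not every pair in this palette is legible as text on background. A minimal sketch for checking pairs, assuming the WCAG 2 contrast formula and its AA minimum of 4.5:1 for normal text (the theme itself specifies neither). The hex values come from the palette; the names `PALETTE`, `luminance`, and `contrast` are hypothetical.

```python
# Hex values are from the palette; the dict and key names are hypothetical.
PALETTE = {
    "charcoal": "#36454f",
    "slate_gray": "#708090",
    "light_gray": "#d3d3d3",
    "white": "#ffffff",
}

# Assumption: WCAG 2 AA minimum contrast for normal-size text.
AA_NORMAL_TEXT = 4.5


def luminance(hex_color: str) -> float:
    """Hypothetical helper: WCAG relative luminance of a #rrggbb color."""
    # Split the string into R, G, B channels scaled to the range 0..1.
    channels = [int(hex_color[i:i + 2], 16) / 255 for i in (1, 3, 5)]
    # Convert each gamma-encoded sRGB channel to linear light.
    r, g, b = (
        c / 12.92 if c <= 0.04045 else ((c + 0.055) / 1.055) ** 2.4
        for c in channels
    )
    return 0.2126 * r + 0.7152 * g + 0.0722 * b


def contrast(first: str, second: str) -> float:
    """Hypothetical helper: contrast ratio between two colors, from 1 to 21."""
    darker, lighter = sorted((luminance(first), luminance(second)))
    return (lighter + 0.05) / (darker + 0.05)


if __name__ == "__main__":
    # Example text/background pairs; the selection is illustrative.
    pairs = [
        ("white", "charcoal"),
        ("charcoal", "light_gray"),
        ("slate_gray", "white"),
        ("white", "light_gray"),
    ]
    for text, background in pairs:
        ratio = contrast(PALETTE[text], PALETTE[background])
        verdict = "pass" if ratio >= AA_NORMAL_TEXT else "fail"
        print(f"{text} on {background}: {ratio:.1f}:1 ({verdict})")
```

Under this check, White on Charcoal and Charcoal on Light Gray clear the threshold. Slate Gray on White lands near 4:1, so it is likely better kept to accents and large text, and White on Light Gray is too faint for text.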

## Typography

- **Headers**: DejaVu Sans Bold
- **Body Text**: DejaVu Sans
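
Both roles share one font family and differ only in weight. A rough sketch of how that could map to CSS, assuming an HTML target with DejaVu Sans installed. The selectors, the `sans-serif` fallback, and the names `FONT_STACK`, `WEIGHTS`, and `typography_css` are assumptions, not part of the theme.

```python
# Family name is from the theme; the sans-serif fallback is an assumption.
FONT_STACK = '"DejaVu Sans", sans-serif'

# Assumed selector mapping. In CSS, 400 is normal weight and 700 is bold.
WEIGHTS = {
    "body": 400,        # Body Text: DejaVu Sans
    "h1, h2, h3": 700,  # Headers: DejaVu Sans Bold
}


def typography_css() -> str:
    """Hypothetical helper: build one CSS rule per selector, one per line."""
    return "\n".join(
        f"{selector} {{ font-family: {FONT_STACK}; font-weight: {weight}; }}"
        for selector, weight in WEIGHTS.items()
    )


if __name__ == "__main__":
    print(typography_css())
```

Requesting Bold through `font-weight` rather than a separate family name means headers should stay bold even when the fallback font is used.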

## Best Used For

Tech presentations, architecture portfolios, design showcases, modern business proposals, and data visualization.
