# Ocean Depths

A professional and calming maritime theme that evokes the serenity of deep ocean waters.

## Color Palette

- **Deep Navy**: `#1a2332` - Primary background color
- **Teal**: `#2d8b8b` - Accent color for highlights and emphasis
- **Seafoam**: `#a8dadc` - Secondary accent for lighter elements
- **Cream**: `#f1faee` - Text and light backgrounds
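
To check which of these colors stay legible on the primary background, here is a minimal sketch that stores the palette and computes contrast ratios with the WCAG 2 formula. The hex values come from the list above. The choice of WCAG as the yardstick and the names `PALETTE`, `relative_luminance`, and `contrast_ratio` are assumptions for illustration, not part of the theme.

```python
# Hypothetical names; only the hex values come from the theme.
PALETTE = {
    "deep_navy": "#1a2332",
    "teal": "#2d8b8b",
    "seafoam": "#a8dadc",
    "cream": "#f1faee",
}


def relative_luminance(hex_color: str) -> float:
    """Return the WCAG 2 relative luminance of a '#rrggbb' sRGB color."""
    digits = hex_color.lstrip("#")
    # Scale each 8-bit channel to the range 0..1.
    channels = [int(digits[i:i + 2], 16) / 255 for i in (0, 2, 4)]
    # Undo the sRGB transfer curve to get linear light values.
    r, g, b = (
        c / 12.92 if c <= 0.04045 else ((c + 0.055) / 1.055) ** 2.4
        for c in channels
    )
    return 0.2126 * r + 0.7152 * g + 0.0722 * b


def contrast_ratio(first: str, second: str) -> float:
    """Return the contrast ratio (1 to 21) between two colors, in either order."""
    darker, lighter = sorted(map(relative_luminance, (first, second)))
    return (lighter + 0.05) / (darker + 0.05)


if __name__ == "__main__":
    # Assumption: WCAG AA is the target (4.5:1 for normal-size text).
    for name in ("cream", "seafoam", "teal"):
        ratio = contrast_ratio(PALETTE[name], PALETTE["deep_navy"])
        print(f"{name} on deep_navy: {ratio:.1f}:1")
```

By this measure, Cream and Seafoam on Deep Navy clear the 4.5:1 AA threshold for normal text. Teal on Deep Navy falls between 3:1 and 4.5:1, so it likely suits large text and highlights better than body copy.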

## Typography

- **Headers**: DejaVu Sans Bold
- **Body Text**: DejaVu Sans
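
Both fonts belong to one family, so headers differ from body text only in weight. A minimal sketch of these settings as CSS, assuming HTML output: the `sans-serif` fallback, the selectors, and the name `typography_css` are assumptions for illustration.

```python
# Assumption: generic sans-serif fallback when DejaVu Sans is not installed.
FONT_STACK = '"DejaVu Sans", sans-serif'


def typography_css() -> str:
    """Hypothetical helper: return one CSS rule per text role."""
    weights = {
        "body": 400,                    # DejaVu Sans (regular weight)
        "h1, h2, h3, h4, h5, h6": 700,  # DejaVu Sans Bold
    }
    return "\n".join(
        f"{selector} {{ font-family: {FONT_STACK}; font-weight: {weight}; }}"
        for selector, weight in weights.items()
    )


if __name__ == "__main__":
    print(typography_css())
```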

## Best Used For

Corporate presentations, financial reports, professional consulting decks, and other content meant to build trust.
