# Sunset Boulevard

A warm, vibrant theme inspired by golden-hour sunsets, suited to energetic and creative presentations.

## Color Palette

- **Burnt Orange**: `#e76f51` - Primary accent color
- **Coral**: `#f4a261` - Secondary warm accent
- **Warm Sand**: `#e9c46a` - Highlighting and backgrounds
- **Deep Purple**: `#264653` - Dark contrast and text
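
One way to check which warm colors can sit behind the dark text color is to compute their contrast ratios. This is a minimal sketch, assuming the WCAG 2 contrast formula and its 4.5:1 level AA threshold for normal-size text as the yardstick. Only the hex values come from the palette; the role keys and function names are hypothetical.

```python
# Hex values come from the palette; the role keys are hypothetical labels.
PALETTE = {
    "primary_accent": "#e76f51",
    "secondary_accent": "#f4a261",
    "background": "#e9c46a",
    "text": "#264653",
}


def relative_luminance(hex_color: str) -> float:
    """Return the WCAG relative luminance of a '#rrggbb' color."""
    digits = hex_color.lstrip("#")
    channels = [int(digits[i:i + 2], 16) / 255 for i in (0, 2, 4)]
    # Convert each gamma-encoded sRGB channel to linear light.
    r, g, b = (
        c / 12.92 if c <= 0.04045 else ((c + 0.055) / 1.055) ** 2.4
        for c in channels
    )
    return 0.2126 * r + 0.7152 * g + 0.0722 * b


def contrast_ratio(first: str, second: str) -> float:
    """Return the contrast ratio of two colors, from 1.0 to 21.0."""
    darker, lighter = sorted(map(relative_luminance, (first, second)))
    return (lighter + 0.05) / (darker + 0.05)


# Assumption: WCAG AA (4.5:1) is the target for normal-size text.
for role in ("background", "secondary_accent", "primary_accent"):
    ratio = contrast_ratio(PALETTE["text"], PALETTE[role])
    print(f"text on {role}: {ratio:.2f}:1, meets AA: {ratio >= 4.5}")
```

By this measure, the dark text color clears 4.5:1 on Warm Sand and Coral but not on Burnt Orange, so Burnt Orange likely works better as an accent than as a background for body text.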

## Typography

- **Headers**: DejaVu Serif Bold
- **Body Text**: DejaVu Sans
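
For HTML-based slides, these font choices might translate to CSS as sketched here. It assumes that "DejaVu Serif Bold" means the DejaVu Serif family at weight 700 and that both fonts are installed. The selectors, the generic fallback families, and the `css_rule` helper are hypothetical.

```python
def css_rule(selector: str, declarations: dict) -> str:
    """Format one CSS rule (hypothetical helper)."""
    body = "".join(
        f"  {name}: {value};\n" for name, value in declarations.items()
    )
    return f"{selector} {{\n{body}}}\n"


# Assumption: headers map to h1-h3, with a generic serif fallback.
headers = css_rule("h1, h2, h3", {
    "font-family": '"DejaVu Serif", serif',
    "font-weight": "700",  # "Bold" is a weight, not part of the family name
})

# Assumption: body text uses the dark text color from the palette.
body_text = css_rule("body", {
    "font-family": '"DejaVu Sans", sans-serif',
    "color": "#264653",
})

stylesheet = headers + "\n" + body_text
print(stylesheet)
```

The generic fallbacks preserve the serif and sans-serif pairing on machines where DejaVu is missing.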

## Best Used For

Creative pitches, marketing presentations, lifestyle brands, event promotions, and inspirational content.
