# Tech Innovation

A bold, modern theme with high-contrast colors, suited to presentations on cutting-edge technology.

## Color Palette

- **Electric Blue**: `#0066ff` - Vibrant primary accent
- **Neon Cyan**: `#00ffff` - Bright highlight color
- **Dark Gray**: `#1e1e1e` - Deep backgrounds
- **White**: `#ffffff` - Clean text and contrast
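
One way to check how well these colors pair is a minimal sketch like the one below. It assumes the WCAG 2 contrast-ratio formula as the measure (the theme itself does not specify one), and the names `PALETTE`, `relative_luminance`, and `contrast_ratio` are hypothetical.

```python
# Hex values come from the palette above; all identifiers are hypothetical.
PALETTE = {
    "electric_blue": "#0066ff",
    "neon_cyan": "#00ffff",
    "dark_gray": "#1e1e1e",
    "white": "#ffffff",
}


def relative_luminance(hex_color: str) -> float:
    """Relative luminance of a '#rrggbb' color (assumption: WCAG 2 definition)."""
    channels = [int(hex_color[i:i + 2], 16) / 255 for i in (1, 3, 5)]
    # Undo the sRGB transfer curve to get linear light values.
    r, g, b = [
        c / 12.92 if c <= 0.04045 else ((c + 0.055) / 1.055) ** 2.4
        for c in channels
    ]
    return 0.2126 * r + 0.7152 * g + 0.0722 * b


def contrast_ratio(first: str, second: str) -> float:
    """Contrast ratio from 1 (identical) to 21 (black on white)."""
    lighter, darker = sorted(
        (relative_luminance(first), relative_luminance(second)), reverse=True
    )
    return (lighter + 0.05) / (darker + 0.05)


# Compare each foreground color against the dark background.
for name in ("white", "neon_cyan", "electric_blue"):
    ratio = contrast_ratio(PALETTE[name], PALETTE["dark_gray"])
    print(f"{name} on dark_gray: {ratio:.1f}:1")
```

Under that formula, White (about 17:1) and Neon Cyan (about 13:1) on Dark Gray clear the WCAG AA threshold of 4.5:1 for normal text. Electric Blue on Dark Gray (about 3.4:1) meets only the 3:1 threshold for large text, so it is likely better kept for headers and accents than for body copy.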

## Typography

- **Headers**: DejaVu Sans Bold
- **Body Text**: DejaVu Sans
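
For HTML-based slides, the fonts and colors could be combined into a stylesheet roughly as in this sketch. The choice of selectors, the `sans-serif` fallback, and the names `THEME` and `build_css` are illustrative assumptions, not part of the theme definition.

```python
# Font and hex values come from the theme; THEME and build_css are hypothetical names.
THEME = {
    "font": "DejaVu Sans",
    "accent": "#0066ff",      # Electric Blue
    "highlight": "#00ffff",   # Neon Cyan
    "background": "#1e1e1e",  # Dark Gray
    "text": "#ffffff",        # White
}


def build_css(theme: dict) -> str:
    """Render the theme as CSS rules, one selector per line."""
    # Assumption: fall back to the generic sans-serif family if the font is missing.
    font_stack = f"'{theme['font']}', sans-serif"
    # Assumption: this selector-to-role mapping is one possible layout.
    rules = {
        "body": {
            "font-family": font_stack,
            "background": theme["background"],
            "color": theme["text"],
        },
        # Headers use the same family at bold weight (DejaVu Sans Bold).
        "h1, h2, h3": {"font-weight": "bold", "color": theme["accent"]},
        "a": {"color": theme["highlight"]},
    }
    lines = []
    for selector, properties in rules.items():
        body = " ".join(f"{key}: {value};" for key, value in properties.items())
        lines.append(f"{selector} {{ {body} }}")
    return "\n".join(lines)


print(build_css(THEME))
```

Because headers and body text share one font family, the header rule inherits it from `body` and only needs to change the weight and color.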

## Best Used For

Tech startups, software launches, innovation showcases, AI/ML presentations, and digital transformation content.
